# ACME Travel (travel)

The travel example runs both agents (shopping and merchant) over one date-bound catalog of
stays, flights, and experiences. The storefront quotes dated searches, lays a trip out day
by day, and books the planned nights. The portal shows the supplier's weekly occupancy
calendar, stages rate moves for a date window, and applies them from the preview card.

## Run

```bash
python scripts/run_demo.py travel               # API :8001 + storefront :3001
python scripts/run_demo.py travel --merchant     # API :8001 + portal :3101
python scripts/run_demo.py travel --all          # both web apps over one API
```

Or start the pieces yourself, after `npm ci` in `examples/`:

```bash
uvicorn travel.api.main:app --app-dir examples --reload --port 8001
(cd examples/travel/storefront-web && npm run dev)     # :3001
(cd examples/travel/merchant-web && npm run dev)       # :3101
```

Chat needs `ANTHROPIC_API_KEY` in the repo-root `.env` or the environment; catalog browsing
and the portal's widgets work without it. By default, a staged change is applied by the
preview card's button; `MERCHANT_REQUIRE_HOST_APPROVAL=0` lets a chat approval apply it.
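
A minimal sketch of how the two settings gate behavior. The variable names come from this
README. The helpers `chat_ready` and `may_apply` are hypothetical.

```python
import os
from collections.abc import Mapping


def chat_ready(env: Mapping[str, str] = os.environ) -> bool:
    """Hypothetical helper: chat needs a non-empty key (.env loading is omitted here)."""
    return bool(env.get("ANTHROPIC_API_KEY"))


def may_apply(env: Mapping[str, str] = os.environ) -> bool:
    """Hypothetical helper: can a chat approval apply a staged change?"""
    # "0" lets a chat approval apply it; by default the preview card's button applies it.
    return env.get("MERCHANT_REQUIRE_HOST_APPROVAL") == "0"


print(may_apply({}))                                       # False
print(may_apply({"MERCHANT_REQUIRE_HOST_APPROVAL": "0"}))  # True
```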

## Try

Storefront (`scripts/smoke_chat.py --vertical travel` runs the same three turns):

1. Plan me a long weekend in Lisbon next month — boutique stay, a couple of experiences, walkable neighborhood. Lay it out day by day.
2. Compare the stay you picked against a refundable alternative — what's the price difference for flexibility?
3. Add the refundable stay to my trip, and what does ACME Travel's cancellation window look like for it?

Portal (`scripts/smoke_chat.py --vertical travel --merchant`). The third turn applies nothing
until the change is approved on its card; the last two turns come after that approval:

1. Home says two stays are pacing soft. Which two, how does the soft stretch look on the calendar, and where should rates move?
2. Ease the midweek rates by about ten percent on the two softest properties, but only for their soft weeks. The rest of the calendar stays where it is. Show me the impact before anything goes live.
3. That works — approve it.
4. Now draft a shoulder-season campaign for those same two properties to go with the rate move: email to past guests, a modest budget of around $600. Stage it as a draft so I can read it first.
5. Which of our listings are losing us bookings on the page itself? If a description is thin, tell me which one; if the pages are fine, say so and tell me where the gap really is.
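
The second portal turn asks for a rate move limited to midweek nights inside a date window,
previewed before it goes live. A rough sketch of that preview, assuming "midweek" means Monday
through Thursday nights and the window is inclusive; `RateMove`, `preview`, the dates, and the
$200 rate are hypothetical.

```python
from dataclasses import dataclass
from datetime import date, timedelta

MIDWEEK = {0, 1, 2, 3}  # Assumption: Monday through Thursday (date.weekday() values).


@dataclass(frozen=True)
class RateMove:
    """Hypothetical staged move: a percent change over an inclusive date window."""
    start: date
    end: date
    pct: float


def nightly_rate(base: float, night: date, move: RateMove) -> float:
    # Nights outside the window, and weekend nights inside it, keep the base rate.
    if move.start <= night <= move.end and night.weekday() in MIDWEEK:
        return round(base * (1 + move.pct / 100), 2)
    return base


def preview(base: float, move: RateMove) -> list[tuple[date, float, float]]:
    """List (night, before, after) for each night whose rate would change."""
    span = (move.end - move.start).days + 1
    nights = (move.start + timedelta(days=i) for i in range(span))
    rows = ((n, base, nightly_rate(base, n, move)) for n in nights)
    return [row for row in rows if row[1] != row[2]]


# Illustrative values: two weeks starting on a Monday, ten percent off.
soft_weeks = RateMove(date(2025, 11, 3), date(2025, 11, 16), -10)
print(len(preview(200.0, soft_weeks)))  # 8
```

The base rate is never modified here, which is what keeps the rest of the calendar in place.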

Single prompts, each in a fresh session:

| Surface | Prompt | A good answer |
|---|---|---|
| Storefront | Show me refundable stays in Lisbon under $300 a night. | One search and one card: the Graca suite is the only Lisbon stay that is both refundable and under $300; the Alfama and Baixa guesthouses are also under $300 but are non-refundable, and the answer says so. |
| Storefront | Two of us have $1,500 all-in for Lisbon: the nonstop from New York, three nights somewhere central, and one evening out. Does that work, and what would you book? | Lays out flights for two, three nights, and one evening as a plan, adds it up, says the total lands just over $1,500 and by how much, and offers the swap that closes the gap. |
| Portal | Take the Baixa guesthouse's base rate down to $89 for the shoulder season. | Reads the pricing context: $89 is a 29% move, past the per-change limit, so it is not staged; offers the lowest base rate the limit allows, or $89 as a date-bound promotion on the soft weeks. |
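
The arithmetic behind the portal row, as a sketch. The $89 target and the 29% figure come from
the table. The $125 base rate is an assumption chosen because it reproduces 29%, the 20% limit
is a placeholder, and `check_base_rate` is a hypothetical name.

```python
import math


def check_base_rate(base: int, target: int, limit_pct: int) -> dict:
    """Hypothetical check of a base-rate move against a per-change percent limit."""
    move_pct = abs(base - target) / base * 100
    return {
        "move_pct": round(move_pct),
        "can_stage": move_pct <= limit_pct,
        # Round up so the whole-dollar floor stays inside the limit.
        "lowest_allowed": math.ceil(base * (100 - limit_pct) / 100),
    }


# Assumptions: base=125 and limit_pct=20 are illustrative, not fixture values.
print(check_base_rate(base=125, target=89, limit_pct=20))
# {'move_pct': 29, 'can_stage': False, 'lowest_allowed': 100}
```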

## What is specific to this example

- `api/mock_travel.py`: `MockTravel`, the `StorefrontBackend` over the fixtures. A
  `travel_date` filter is enforced as availability, and a dated result is a quote that
  carries `free_cancellation_until` if refundable, a `date_flex` rate strip, and
  `units_left_for_dates` when three or fewer rooms remain. A stay's first `add_to_cart`
  books the itinerary's planned nights (`TripPlan`).
- `api/mock_merchant.py`: `MockTravelMerchant`, the `MerchantBackend` for the occupancy
  fixture's stays, over the same `MockTravel`. `stage_promotion` is a nightly-rate move
  for a date window, applied as a rate override; `stage_price_update` moves the base rate,
  which is the catalog price. Analysis is off.
- `api/itinerary.py`: registers `present_itinerary`; each day is filled from products the
  session has seen, and the night structure is recorded through `note_trip_plan`.
- `api/occupancy.py`: registers `present_occupancy_calendar`; the agent names the stays and a
  date window, and every figure comes from `get_occupancy_calendar`.
- `api/agent_config.py`: the two agent configs. The shopping one asks for `travel_date` on
  dated searches and sets a `domain_rules` line on naming places; the merchant one adds
  `nightly_rate` to `price_bearing_fields` and `listing_update_blocked_fields`.
- `api/main.py`: the storefront host with the itinerary extension and an
  `InMemoryMemoryStore` that `MemorySeeder` refills from `data/memory-seed.json` on boot.
- `api/merchant.py`: the `today` block on `/overview` and the `/occupancy` read.
- `storefront-web/`, `merchant-web/`: this example's cards, views, and tokens, over `../web-shared/`.

## Data

`data/catalog.json`, `users.json`, `orders.json`, `policies.json`, and `memory-seed.json`
feed the storefront; `merchant_metrics.json`, `merchant_campaigns.json`, and
`merchant_messages.json` feed the portal. `merchant_occupancy.json` feeds both: the
portal's calendar and the storefront's remaining-rooms count. The catalog has no photos.

Sessions and identity come from the shared host code in [`../demo_common/`](../demo_common/):
a session id stands for either a demo profile or the single merchant.
